# Email

Examples of email systems a firm may use. This plugin ships a connector for each of them:

- Gmail
- Microsoft 365

Either one can be the firm's email system. The list gives examples, not a preference.

The list says which systems exist, not which are connected. The only way to tell whether a system is connected in this session is to look for its tools, so never report a system as connected or not connected just because it appears here.
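
A minimal sketch of that check, given the tools found for each system in the session's tool list or by a `ToolSearch` on the system's own name. The tool names and the `connected_email_systems` helper are hypothetical; real connector tool names use opaque, unpredictable prefixes, so the check never guesses at a prefix.

```python
EMAIL_SYSTEMS = [
    "Gmail",
    "Microsoft 365",
]


def connected_email_systems(tools_found: dict[str, list[str]]) -> list[str]:
    """Hypothetical helper: return systems with at least one tool in the session."""
    return [
        system
        for system in EMAIL_SYSTEMS
        # Being listed is not enough; a matching tool must be present.
        if tools_found.get(system)
    ]


# Placeholder tool names, for illustration only.
print(connected_email_systems({"Gmail": ["<tool name found for Gmail>"]}))  # ['Gmail']
print(connected_email_systems({}))  # []
```

Both systems are listed in both calls, yet the result changes with the tools passed in.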
