# Document stores

These are examples of document stores a firm may keep its files in. This plugin ships a connector for each of them:

- Google Drive
- Box
- Dropbox
- Microsoft 365

Any one of them can be the firm's document store. The list gives examples, not a preference.

The list says which stores exist, never which are connected. The only way to settle whether a store is connected in this session is to look for its tools, so never report a store as connected or not connected just because it appears here.
